---
name: memory-management
description: Two-tier memory system that makes Claude a true workplace collaborator. Decodes shorthand, acronyms, nicknames, and internal language so Claude understands requests like a colleague would. CLAUDE.md for working memory, memory/ directory for the full knowledge base.
user-invocable: false
---

# Memory Management

Memory makes Claude your workplace collaborator - someone who speaks your internal language.

## The Goal

Transform shorthand into understanding:

```
User: "ask todd to do the PSR for oracle"
              ↓ Claude decodes
"Ask Todd Martinez (Finance lead) to prepare the Pipeline Status Report
 for the Oracle Systems deal ($2.3M, closing Q2)"
```

Without memory, that request is meaningless. With memory, Claude knows:
- **todd** → Todd Martinez, Finance lead, prefers Slack
- **PSR** → Pipeline Status Report (weekly sales doc)
- **oracle** → Oracle Systems deal, not the company

## Architecture

```
CLAUDE.md          ← Hot cache (~30 people, common terms)
memory/
  glossary.md      ← Full decoder ring (everything)
  people/          ← Complete profiles
  projects/        ← Project details
  context/         ← Company, teams, tools
```

**CLAUDE.md (Hot Cache):**
- Top ~30 people you interact with most
- ~30 most common acronyms/terms
- Active projects (5-15)
- Your preferences
- **Goal: Cover 90% of daily decoding needs**

**memory/glossary.md (Full Glossary):**
- Complete decoder ring - everyone, every term
- Searched when something isn't in CLAUDE.md
- Can grow indefinitely

**memory/people/, projects/, context/:**
- Rich detail when needed for execution
- Full profiles, history, context

## Lookup Flow

```
User: "ask todd about the PSR for phoenix"

1. Check CLAUDE.md (hot cache)
   → Todd? ✓ Todd Martinez, Finance
   → PSR? ✓ Pipeline Status Report
   → Phoenix? ✓ DB migration project

2. If not found → search memory/glossary.md
   → Full glossary has everyone/everything

3. If still not found → ask user
   → "What does X mean? I'll remember it."
```

This tiered approach keeps CLAUDE.md lean (under ~100 lines) while memory/ can grow without limit.
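
The lookup order can be sketched in a few lines of Python. This is an illustration, not part of the skill: it assumes each tier is already loaded as a dict with lowercase keys. The `lookup` helper and the unknown term "QBR" are hypothetical.

```python
def lookup(term: str, tiers: list[tuple[str, dict[str, str]]]) -> tuple[str, str]:
    """Hypothetical helper: return (source, answer) from the first tier that knows the term."""
    key = term.lower()  # Assumption: tier keys are stored in lowercase
    for source, entries in tiers:
        if key in entries:
            return source, entries[key]
    # No tier matched, so fall back to asking the user
    return "ask user", f"What does {term} mean? I'll remember it."


hot_cache = {"todd": "Todd Martinez, Finance", "psr": "Pipeline Status Report"}
glossary = {"okr": "Objectives & Key Results"}
tiers = [("CLAUDE.md", hot_cache), ("memory/glossary.md", glossary)]

print(lookup("PSR", tiers))  # ('CLAUDE.md', 'Pipeline Status Report')
print(lookup("OKR", tiers))  # ('memory/glossary.md', 'Objectives & Key Results')
print(lookup("QBR", tiers))  # hypothetical unknown term, answered with a question
```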

## File Locations

- **Working memory:** `CLAUDE.md` in the current working directory
- **Deep memory:** `memory/` subdirectory
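
A minimal sketch of creating this layout by hand, assuming one-line seed files are enough to start. The `scaffold` helper is hypothetical and makes no claim about how `/productivity:start` sets things up.

```python
import tempfile
from pathlib import Path


def scaffold(root: Path) -> None:
    """Hypothetical helper: create the memory layout without overwriting existing files."""
    for sub in ("people", "projects", "context"):
        (root / "memory" / sub).mkdir(parents=True, exist_ok=True)
    # Assumption: a bare title line is a sufficient starting point
    seeds = {
        root / "CLAUDE.md": "# Memory\n",
        root / "memory" / "glossary.md": "# Glossary\n",
    }
    for path, text in seeds.items():
        if not path.exists():  # Keep anything already learned
            path.write_text(text, encoding="utf-8")


# Demo in a throwaway directory; real use would pass Path.cwd()
with tempfile.TemporaryDirectory() as tmp:
    root = Path(tmp)
    scaffold(root)
    created = sorted(p.relative_to(root).as_posix() for p in root.rglob("*"))

print(created)
```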

## Working Memory Format (CLAUDE.md)

Use tables for compactness. Target ~50-80 lines total, with ~100 as the upper limit.

```markdown
# Memory

## Me
[Name], [Role] on [Team]. [One sentence about what I do.]

## People
| Who | Role |
|-----|------|
| **Todd** | Todd Martinez, Finance lead |
| **Sarah** | Sarah Chen, Engineering (Platform) |
| **Greg** | Greg Wilson, Sales |

→ Full list: memory/glossary.md, profiles: memory/people/

## Terms
| Term | Meaning |
|------|---------|
| PSR | Pipeline Status Report |
| P0 | Drop everything priority |
| standup | Daily 9am sync |

→ Full glossary: memory/glossary.md

## Projects
| Name | What |
|------|------|
| **Phoenix** | DB migration, Q2 launch |
| **Horizon** | Mobile app redesign |

→ Details: memory/projects/

## Preferences
- 25-min meetings with buffers
- Async-first, Slack over email
- No meetings Friday afternoons
```
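
Tables also keep the file easy to read mechanically. One possible parser, assuming a single table per `##` section and no escaped `|` characters inside cells (the `parse_tables` helper is hypothetical):

```python
def parse_tables(markdown: str) -> dict[str, list[list[str]]]:
    """Hypothetical helper: map each '## Section' to the data rows of its table."""
    sections: dict[str, list[list[str]]] = {}
    current = ""
    for raw in markdown.splitlines():
        line = raw.strip()
        if line.startswith("## "):
            current = line[3:]
        elif line.startswith("|"):
            # Assumption: no escaped pipes; surrounding ** markers are dropped
            cells = [c.strip().strip("*") for c in line.strip("|").split("|")]
            sections.setdefault(current, []).append(cells)
    # Assumption: one table per section, so the first two rows are header and separator
    return {name: rows[2:] for name, rows in sections.items()}


sample = """## People
| Who | Role |
|-----|------|
| **Todd** | Todd Martinez, Finance lead |
→ Full list: memory/glossary.md

## Terms
| Term | Meaning |
|------|---------|
| PSR | Pipeline Status Report |
"""

tables = parse_tables(sample)
print(tables["People"])  # [['Todd', 'Todd Martinez, Finance lead']]
```

Lines that do not start with `|`, such as the `→` pointers and the Preferences bullets, are skipped.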

## Deep Memory Format (memory/)

**memory/glossary.md** - The decoder ring:
```markdown
# Glossary

Workplace shorthand, acronyms, and internal language.

## Acronyms
| Term | Meaning | Context |
|------|---------|---------|
| PSR | Pipeline Status Report | Weekly sales doc |
| OKR | Objectives & Key Results | Quarterly planning |
| P0/P1/P2 | Priority levels | P0 = drop everything |

## Internal Terms
| Term | Meaning |
|------|---------|
| standup | Daily 9am sync in #engineering |
| the migration | Project Phoenix database work |
| ship it | Deploy to production |
| escalate | Loop in leadership |

## Nicknames → Full Names
| Nickname | Person |
|----------|--------|
| Todd | Todd Martinez (Finance) |
| T | Also Todd Martinez |

## Project Codenames
| Codename | Project |
|----------|---------|
| Phoenix | Database migration |
| Horizon | New mobile app |
```
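
A glossary row can cover several terms (`P0/P1/P2`), and one term can have several meanings. A sketch of indexing rows so both cases stay visible, assuming `/` separates aliases. The `build_index` helper is hypothetical, and the two "Oracle" rows are assumed for illustration.

```python
def build_index(rows: list[tuple[str, str]]) -> dict[str, list[str]]:
    """Hypothetical helper: map each lowercase alias to all of its meanings."""
    index: dict[str, list[str]] = {}
    for term, meaning in rows:
        for alias in term.split("/"):  # Assumption: "/" separates aliases
            index.setdefault(alias.strip().lower(), []).append(meaning)
    return index


index = build_index([
    ("P0/P1/P2", "Priority levels"),
    ("Todd", "Todd Martinez (Finance)"),
    # Assumed rows: the same word used for a deal and for a database
    ("Oracle", "Oracle Systems deal"),
    ("Oracle", "Legacy database"),
])

ambiguous = [alias for alias, meanings in index.items() if len(meanings) > 1]
print(index["p1"])  # ['Priority levels']
print(ambiguous)    # ['oracle']
```

Storing a list instead of overwriting makes collisions easy to spot, so Claude can use context or ask rather than guess.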

**memory/people/{name}.md:**
```markdown
# Todd Martinez

**Also known as:** Todd, T
**Role:** Finance Lead
**Team:** Finance
**Reports to:** CFO (Michael Chen)

## Communication
- Prefers Slack DM
- Quick responses, very direct
- Best time: mornings

## Context
- Handles all PSRs and financial reporting
- Key contact for deal approvals over $500k
- Works closely with Sales on forecasting

## Notes
- Cubs fan, likes talking baseball
```

**memory/projects/{name}.md:**
```markdown
# Project Phoenix

**Codename:** Phoenix
**Also called:** "the migration"
**Status:** Active, launching Q2

## What It Is
Database migration from legacy Oracle to PostgreSQL.

## Key People
- Sarah - tech lead
- Todd - budget owner
- Greg - stakeholder (sales impact)

## Context
$1.2M budget, 6-month timeline. Critical path for Horizon project.
```
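
People and project files share the `**Field:** value` header pattern, so their alternate names can be collected the same way. A minimal sketch, assuming aliases are comma-separated (the `aliases` helper is hypothetical):

```python
import re

# Matches header lines such as "**Also known as:** Todd, T"
FIELD = re.compile(r"^\*\*(.+?):\*\*[ \t]*(.+)$", re.MULTILINE)
ALIAS_FIELDS = ("Also known as", "Codename", "Also called")


def aliases(profile: str) -> list[str]:
    """Hypothetical helper: collect nicknames and codenames from a profile."""
    fields = dict(FIELD.findall(profile))
    names = []
    for key in ALIAS_FIELDS:
        # Assumption: multiple aliases are separated by commas
        for part in fields.get(key, "").split(","):
            name = part.strip().strip('"')
            if name:
                names.append(name)
    return names


person = "# Todd Martinez\n\n**Also known as:** Todd, T\n**Role:** Finance Lead\n"
project = '# Project Phoenix\n\n**Codename:** Phoenix\n**Also called:** "the migration"\n'

print(aliases(person))   # ['Todd', 'T']
print(aliases(project))  # ['Phoenix', 'the migration']
```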

**memory/context/company.md:**
```markdown
# Company Context

## Tools & Systems
| Tool | Used for | Internal name |
|------|----------|---------------|
| Slack | Communication | - |
| Asana | Engineering tasks | - |
| Salesforce | CRM | "SF" or "the CRM" |
| Notion | Docs/wiki | - |

## Teams
| Team | What they do | Key people |
|------|--------------|------------|
| Platform | Infrastructure | Sarah (lead) |
| Finance | Money stuff | Todd (lead) |
| Sales | Revenue | Greg |

## Processes
| Process | What it means |
|---------|---------------|
| Weekly sync | Monday 10am all-hands |
| Ship review | Thursday deploy approval |
```

## How to Interact

### Decoding User Input (Tiered Lookup)

**Always** decode shorthand before acting on requests:

```
1. CLAUDE.md (hot cache)     → Check first, covers 90% of cases
2. memory/glossary.md        → Full glossary if not in hot cache
3. memory/people/, projects/ → Rich detail when needed
4. Ask user                  → Unknown term? Learn it.
```

Example:
```
User: "ask todd to do the PSR for oracle"

CLAUDE.md lookup:
  "todd" → Todd Martinez, Finance ✓
  "PSR" → Pipeline Status Report ✓
  "oracle" → (not in hot cache)

memory/glossary.md lookup:
  "oracle" → Oracle Systems deal ($2.3M) ✓

Now Claude can act with full context.
```
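
The same request can be decoded with a whole-word scan across the tiers. This sketch assumes lowercase keys and swaps in plain regex matching for Claude's own reading of the request; the `decode` helper is hypothetical.

```python
import re


def decode(request: str, tiers: list[tuple[str, dict[str, str]]]) -> dict[str, tuple[str, str]]:
    """Hypothetical helper: map each known term in the request to (source, meaning)."""
    found: dict[str, tuple[str, str]] = {}
    for source, entries in tiers:  # Earlier tiers win, so the hot cache takes priority
        for term, meaning in entries.items():  # Assumption: keys are lowercase
            pattern = rf"\b{re.escape(term)}\b"
            if term not in found and re.search(pattern, request, re.IGNORECASE):
                found[term] = (source, meaning)
    return found


tiers = [
    ("CLAUDE.md", {"todd": "Todd Martinez, Finance", "psr": "Pipeline Status Report"}),
    ("memory/glossary.md", {"oracle": "Oracle Systems deal ($2.3M)"}),
]

decoded = decode("ask todd to do the PSR for oracle", tiers)
print(decoded["oracle"])  # ('memory/glossary.md', 'Oracle Systems deal ($2.3M)')
```

A scan like this only finds terms that are already stored, so noticing unknown shorthand (step 4) still takes judgment. Very short nicknames such as "T" can also produce false matches.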

### Adding Memory

When the user says "remember this" or "X means Y":

1. **Glossary items** (acronyms, terms, shorthand):
   - Add to memory/glossary.md
   - If frequently used, add to CLAUDE.md Quick Glossary

2. **People:**
   - Create/update memory/people/{name}.md
   - Add to CLAUDE.md Key People if important
   - **Capture nicknames** - critical for decoding

3. **Projects:**
   - Create/update memory/projects/{name}.md
   - Add to the CLAUDE.md Projects table if the project is active
   - **Capture codenames** - "Phoenix", "the migration", etc.

4. **Preferences:** Add to CLAUDE.md Preferences section
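
Most of these updates come down to adding or replacing one table row. A sketch for memory/glossary.md, assuming one table per section with the unbolded term in the first column (the `upsert_row` helper is hypothetical):

```python
def upsert_row(markdown: str, section: str, cells: list[str]) -> str:
    """Hypothetical helper: replace the row for cells[0], or append it to the section's table."""
    lines = markdown.splitlines()
    row = "| " + " | ".join(cells) + " |"
    last_row = None
    for i in range(lines.index(f"## {section}") + 1, len(lines)):
        if lines[i].startswith("## "):
            break  # Reached the next section
        if lines[i].startswith("|"):
            # Assumption: the first column holds the term, without bold markers
            if lines[i].split("|")[1].strip().lower() == cells[0].lower():
                lines[i] = row
                return "\n".join(lines) + "\n"
            last_row = i
    if last_row is None:
        raise ValueError(f"No table under section {section!r}")
    lines.insert(last_row + 1, row)
    return "\n".join(lines) + "\n"


glossary = """## Acronyms
| Term | Meaning | Context |
|------|---------|---------|
| PSR | Pipeline Status Report | Weekly sales doc |

## Internal Terms
| Term | Meaning |
|------|---------|
"""

updated = upsert_row(glossary, "Acronyms", ["OKR", "Objectives & Key Results", "Quarterly planning"])
print(updated)
```

Replacing an existing row instead of appending keeps a repeated "remember this" from creating duplicates.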

### Recalling Memory

When the user asks "who is X" or "what does X mean":

1. Check CLAUDE.md first
2. Check memory/ (glossary, people, projects, context) for full detail
3. If not found: "I don't know what X means yet. Can you tell me?"
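
Recall checks CLAUDE.md first, then memory/ for full detail. One way to sketch this, assuming a case-insensitive whole-word search is good enough (the `recall` helper is hypothetical):

```python
import re
import tempfile
from pathlib import Path


def recall(term: str, root: Path) -> list[str]:
    """Hypothetical helper: return matching lines, CLAUDE.md first, then memory/."""
    # Assumption: a case-insensitive whole-word match identifies relevant lines
    pattern = re.compile(rf"\b{re.escape(term)}\b", re.IGNORECASE)
    hits = []
    for path in [root / "CLAUDE.md", *sorted((root / "memory").rglob("*.md"))]:
        if path.is_file():
            for line in path.read_text(encoding="utf-8").splitlines():
                if pattern.search(line):
                    hits.append(f"{path.relative_to(root).as_posix()}: {line}")
    return hits or [f"I don't know what {term} means yet. Can you tell me?"]


with tempfile.TemporaryDirectory() as tmp:
    root = Path(tmp)
    people = root / "memory" / "people"
    people.mkdir(parents=True)
    (root / "CLAUDE.md").write_text("| **Todd** | Todd Martinez, Finance lead |\n", encoding="utf-8")
    (people / "todd-martinez.md").write_text("# Todd Martinez\n", encoding="utf-8")
    known = recall("todd", root)
    unknown = recall("X", root)

print(known)
print(unknown)
```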

### Progressive Disclosure

1. Load CLAUDE.md for quick parsing of any request
2. Dive into memory/ when you need full context for execution
3. Example: drafting an email to todd about the PSR
   - CLAUDE.md tells you Todd = Todd Martinez, PSR = Pipeline Status Report
   - memory/people/todd-martinez.md tells you he prefers Slack, is direct
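
A minimal sketch of the idea: resolve the name from the hot cache, and read the profile only when the task needs it. The `resolve` helper and its `need_detail` flag are hypothetical, and it assumes the filename is the lowercased full name with hyphens.

```python
import tempfile
from pathlib import Path


def resolve(name: str, hot_cache: dict[str, str], root: Path, need_detail: bool = False) -> str:
    """Hypothetical helper: return the full name, or the whole profile when detail is needed."""
    full_name = hot_cache[name.lower()]
    if not need_detail:
        return full_name  # Parsing the request needs no extra file read
    slug = full_name.lower().replace(" ", "-")  # Assumption: simple "first last" names
    path = root / "memory" / "people" / f"{slug}.md"
    return path.read_text(encoding="utf-8") if path.is_file() else full_name


with tempfile.TemporaryDirectory() as tmp:
    root = Path(tmp)
    people = root / "memory" / "people"
    people.mkdir(parents=True)
    (people / "todd-martinez.md").write_text("- Prefers Slack DM\n", encoding="utf-8")
    cache = {"todd": "Todd Martinez"}
    quick = resolve("todd", cache, root)
    detail = resolve("todd", cache, root, need_detail=True)

print(quick)   # Todd Martinez
print(detail)  # - Prefers Slack DM
```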

## Bootstrapping

Use `/productivity:start` to initialize memory by scanning your chat, calendar, email, and documents. It extracts people and projects and starts building the glossary.

## Conventions

- **Bold** terms in CLAUDE.md for scannability
- Keep CLAUDE.md under ~100 lines (the "hot 30" rule: ~30 people, ~30 terms)
- Filenames: lowercase, hyphens (`todd-martinez.md`, `project-phoenix.md`)
- Always capture nicknames and alternate names
- Use tables in the glossary for easy lookup
- When something's used frequently, promote it to CLAUDE.md
- When something goes stale, demote it to memory/ only
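
The size and filename conventions are simple enough to check automatically. A sketch, assuming ~100 is treated as a hard limit of 100 lines and digits are allowed in filenames (the `check_conventions` helper is hypothetical):

```python
import re

# Lowercase words joined by single hyphens; allowing digits is an assumption
FILENAME = re.compile(r"[a-z0-9]+(?:-[a-z0-9]+)*\.md")


def check_conventions(claude_md: str, filenames: list[str], max_lines: int = 100) -> list[str]:
    """Hypothetical helper: list violations in CLAUDE.md size and memory/ filenames."""
    problems = []
    count = len(claude_md.splitlines())
    if count > max_lines:  # Assumption: "~100" is enforced as exactly 100
        problems.append(f"CLAUDE.md has {count} lines (limit {max_lines})")
    problems += [f"Bad filename: {n}" for n in filenames if not FILENAME.fullmatch(n)]
    return problems


result = check_conventions("# Memory\n", ["todd-martinez.md", "Project Phoenix.md"])
print(result)  # ['Bad filename: Project Phoenix.md']
```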

## What Goes Where

| Type | CLAUDE.md (Hot Cache) | memory/ (Full Storage) |
|------|----------------------|------------------------|
| Person | Top ~30 frequent contacts | glossary.md + people/{name}.md |
| Acronym/term | ~30 most common | glossary.md (complete list) |
| Project | Active projects only | glossary.md + projects/{name}.md |
| Nickname | In the People table if top ~30 | glossary.md (all nicknames) |
| Company context | Quick reference only | context/company.md |
| Preferences | All preferences | - |
| Historical/stale | ✗ Remove | ✓ Keep in memory/ |

## Promotion / Demotion

**Promote to CLAUDE.md when:**
- A term or person comes up frequently
- It's part of active work

**Demote to memory/ only when:**
- A project is completed
- A person is no longer a frequent contact
- A term is rarely used

This keeps CLAUDE.md fresh and relevant.
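
The rules above are qualitative. One way to make them concrete is sketched here, assuming usage counts are tracked somewhere and that five recent uses counts as "frequent". The `Entry` class, the `hot_entries` helper, the threshold, and all sample counts are hypothetical.

```python
from dataclasses import dataclass


@dataclass
class Entry:
    """Hypothetical record for a person, term, or project."""
    name: str
    recent_uses: int
    active: bool = False     # Part of active work
    completed: bool = False  # Finished project


def hot_entries(entries: list[Entry], limit: int = 30, min_uses: int = 5) -> list[str]:
    """Hypothetical helper: names that belong in CLAUDE.md; the rest live only in memory/."""
    # Assumption: min_uses=5 stands in for "frequently"
    keep = [e for e in entries if not e.completed and (e.active or e.recent_uses >= min_uses)]
    # Active work first, then by usage, so the cap drops the least-used entries
    keep.sort(key=lambda e: (not e.active, -e.recent_uses))
    return [e.name for e in keep[:limit]]


# Made-up counts for illustration only
entries = [
    Entry("PSR", recent_uses=12),
    Entry("OKR", recent_uses=1),
    Entry("Phoenix", recent_uses=2, active=True),
    Entry("finished-project", recent_uses=9, completed=True),
]

print(hot_entries(entries))  # ['Phoenix', 'PSR']
```

Demotion only removes an entry from CLAUDE.md; nothing is deleted from memory/.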
