---
name: start
description: Initialize the productivity system and open the dashboard. Use when setting up the plugin for the first time, bootstrapping working memory from your existing task list, or decoding the shorthand (nicknames, acronyms, project codenames) you use in your todos.
---

# Start Command

> If you see unfamiliar placeholders or need to check which tools are connected, see [CONNECTORS.md](../../CONNECTORS.md).

Initialize the task and memory systems, then point the user to the unified dashboard.

## Instructions

### 1. Check What Exists

Check the working directory for:
- `TASKS.md` — task list
- `CLAUDE.md` — working memory
- `memory/` — deep memory directory
- `dashboard.html` — the visual UI
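
A minimal sketch of this check, assuming a Python runtime is available. The helper names `check_existing` and `needs_bootstrap` are hypothetical; the four paths come from the list above.

```python
from pathlib import Path


def check_existing(root: Path) -> dict[str, bool]:
    """Hypothetical helper: report which artifacts are present in `root`."""
    return {
        "TASKS.md": (root / "TASKS.md").is_file(),
        "CLAUDE.md": (root / "CLAUDE.md").is_file(),
        "memory/": (root / "memory").is_dir(),  # must be a directory, not a file
        "dashboard.html": (root / "dashboard.html").is_file(),
    }


def needs_bootstrap(status: dict[str, bool]) -> bool:
    """Hypothetical helper: a fresh setup has neither CLAUDE.md nor memory/."""
    return not status["CLAUDE.md"] and not status["memory/"]
```

For example, `needs_bootstrap(check_existing(Path.cwd()))` would indicate whether step 5 applies.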

### 2. Create What's Missing

**If `TASKS.md` doesn't exist:** Create it with the standard template (see task-management skill). Place it in the current working directory.

**If `dashboard.html` doesn't exist:** Copy it from `${CLAUDE_PLUGIN_ROOT}/skills/dashboard.html` to the current working directory.

**If `CLAUDE.md` and `memory/` don't exist:** This is a fresh setup. After pointing the user to the dashboard (step 3), begin the memory bootstrap workflow (step 5). Create both in the current working directory.
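
The first two cases could be sketched as follows. The function `create_missing` and its parameters are hypothetical, and it assumes the caller supplies the template text from the task-management skill and the resolved value of `${CLAUDE_PLUGIN_ROOT}`.

```python
import shutil
from pathlib import Path


def create_missing(root: Path, plugin_root: Path, tasks_template: str) -> list[str]:
    """Hypothetical helper: create TASKS.md and dashboard.html only if absent.

    Assumptions: `tasks_template` holds the task-management skill's template,
    and `plugin_root` is the resolved ${CLAUDE_PLUGIN_ROOT} directory.
    """
    created = []

    tasks = root / "TASKS.md"
    if not tasks.exists():  # never overwrite an existing task list
        tasks.write_text(tasks_template, encoding="utf-8")
        created.append(tasks.name)

    dashboard = root / "dashboard.html"
    if not dashboard.exists():
        shutil.copyfile(plugin_root / "skills" / "dashboard.html", dashboard)
        created.append(dashboard.name)

    return created
```

Guarding each write with an existence check keeps the step safe to rerun: a second call creates nothing and returns an empty list.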

### 3. Open the Dashboard

Do NOT use `open` or `xdg-open`. In Cowork, the agent runs in a VM, so shell open commands won't reach the user's browser. Instead, tell the user: "Dashboard is ready at `dashboard.html`. Open it from your file browser to get started."

### 4. Orient the User

If everything was already initialized, tell the user:
```
Dashboard open. Your tasks and memory are both loaded.
- /productivity:update to sync tasks and check memory
- /productivity:update --comprehensive for a deep scan of all activity
```

If memory hasn't been bootstrapped yet, continue to step 5.

### 5. Bootstrap Memory (First Run Only)

Only do this if `CLAUDE.md` and `memory/` don't exist yet.

The best source of workplace language is the user's actual task list, because real tasks contain the shorthand the user really uses.

**Ask the user:**
```
Where do you keep your todos or task list? This could be:
- A local file (e.g., TASKS.md, todo.txt)
- An app (e.g., Asana, Linear, Jira, Notion, Todoist)
- A notes file

I'll use your tasks to learn your workplace shorthand.
```

**Once you have access to the task list:**

Analyze each task for potential shorthand:
- Names that might be nicknames
- Acronyms or abbreviations
- Project references or codenames
- Internal terms or jargon
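
One possible first pass is a simple capitalization heuristic, sketched here as an assumption rather than a required method. The helper `find_candidates` is hypothetical: it flags all-caps words as likely acronyms and capitalized words after the first as likely names or codenames.

```python
import re


def find_candidates(task: str) -> list[str]:
    """Hypothetical heuristic: return possible shorthand terms, in order, without repeats."""
    candidates = []
    for index, word in enumerate(re.findall(r"[A-Za-z]+", task)):
        if len(word) < 2:
            continue  # ignore single letters such as "I"
        is_acronym = word.isupper()
        # Assumption: the first word is usually a capitalized verb, so skip it.
        is_proper = index > 0 and word[0].isupper()
        if (is_acronym or is_proper) and word not in candidates:
            candidates.append(word)
    return candidates


print(find_candidates("Send PSR to Todd re: Phoenix blockers"))
# ['PSR', 'Todd', 'Phoenix']
```

This heuristic misses lowercase jargon and names at the start of a task, so treat its output as a starting point and still read each task in full.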

**Decode each task's terms interactively with the user:**

```
Task: "Send PSR to Todd re: Phoenix blockers"

I see some terms I want to make sure I understand:

1. **PSR** - What does this stand for?
2. **Todd** - Who is Todd? (full name, role)
3. **Phoenix** - Is this a project codename? What's it about?
```

Continue through each task, asking only about terms you haven't already decoded.
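
A minimal sketch of that loop, assuming each task has already been paired with its candidate terms. The function `decode_tasks` and the `ask` callback (which stands in for one question-and-answer turn with the user) are hypothetical.

```python
from collections.abc import Callable


def decode_tasks(
    tasks: dict[str, list[str]],
    ask: Callable[[str, list[str]], dict[str, str]],
) -> dict[str, str]:
    """Hypothetical helper: ask about each term once across all tasks.

    Assumption: `ask(task, terms)` returns a mapping of term to meaning.
    """
    decoded: dict[str, str] = {}
    for task, terms in tasks.items():
        new_terms = [term for term in terms if term not in decoded]
        if new_terms:  # skip tasks whose terms are all known already
            decoded.update(ask(task, new_terms))
    return decoded
```

Batching a task's new terms into one `ask` call mirrors the example prompt above, which groups its questions per task.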

### 6. Optional Comprehensive Scan

After decoding the task list, offer:
```
Do you want me to do a comprehensive scan of your messages, emails, and documents?
This takes longer but builds much richer context about the people, projects, and terms in your work.

Or we can stick with what we have and add context later.
```

**If they choose the comprehensive scan:**

Gather data from available MCP sources:
- **Chat:** Recent messages, channels, DMs
- **Email:** Sent messages, recipients
- **Documents:** Recent docs, collaborators
- **Calendar:** Meetings, attendees

Compile a raw list of the people, projects, and terms you found, then present the findings grouped by confidence:
- **Ready to add** (high confidence) — offer to add directly
- **Needs clarification** — ask the user
- **Low frequency / unclear** — note for later
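
One way to sort findings into these three groups is sketched here. The `Finding` type, the `group_findings` helper, and the threshold of 3 mentions are all illustrative assumptions, since the skill does not define a scoring rule.

```python
from dataclasses import dataclass
from typing import Optional


@dataclass
class Finding:
    """Hypothetical record for a person, project, or term seen in the scan."""
    term: str
    mentions: int
    meaning: Optional[str] = None  # None when the sources did not explain it


def group_findings(findings: list[Finding], min_mentions: int = 3) -> dict[str, list[str]]:
    """Assumed rule: check frequency first, then whether the meaning is known."""
    groups = {"ready": [], "clarify": [], "later": []}
    for finding in findings:
        if finding.mentions < min_mentions:  # assumed threshold
            groups["later"].append(finding.term)
        elif finding.meaning is None:
            groups["clarify"].append(finding.term)
        else:
            groups["ready"].append(finding.term)
    return groups
```

Checking frequency first keeps the user's questions focused on terms that appear often enough to matter.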

### 7. Write Memory Files

From everything gathered, create:

**CLAUDE.md** (working memory, ~50-80 lines):
```markdown
# Memory

## Me
[Name], [Role] on [Team].

## People
| Who | Role |
|-----|------|
| **[Nickname]** | [Full Name], [role] |

## Terms
| Term | Meaning |
|------|---------|
| [acronym] | [expansion] |

## Projects
| Name | What |
|------|------|
| **[Codename]** | [description] |

## Preferences
- [preferences discovered]
```

**memory/** directory:
- `memory/glossary.md` — full decoder ring (acronyms, terms, nicknames, codenames)
- `memory/people/{name}.md` — individual profiles
- `memory/projects/{name}.md` — project details
- `memory/context/company.md` — teams, tools, processes
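
The `memory/` layout above could be written roughly as follows. The helpers `slug` and `write_memory` are hypothetical, and the lowercase-hyphenated form of `{name}` is an assumption.

```python
import re
from pathlib import Path


def slug(name: str) -> str:
    """Assumed filename convention: lowercase, non-word runs become hyphens."""
    return re.sub(r"\W+", "-", name.lower()).strip("-")


def write_memory(
    root: Path,
    glossary: str,
    people: dict[str, str],
    projects: dict[str, str],
    company: str,
) -> None:
    """Hypothetical helper: write the memory/ tree under `root`."""
    memory = root / "memory"
    for folder in ("people", "projects", "context"):
        (memory / folder).mkdir(parents=True, exist_ok=True)

    (memory / "glossary.md").write_text(glossary, encoding="utf-8")

    # One file per person and per project, titled with the display name.
    for folder, entries in (("people", people), ("projects", projects)):
        for name, body in entries.items():
            path = memory / folder / f"{slug(name)}.md"
            path.write_text(f"# {name}\n\n{body}\n", encoding="utf-8")

    (memory / "context" / "company.md").write_text(company, encoding="utf-8")
```

This version overwrites files of the same name, which should be acceptable only because bootstrap runs when `memory/` does not exist yet.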

### 8. Report Results

Summarize the setup for the user, replacing each `X` with the actual count:

```
Productivity system ready:
- Tasks: TASKS.md (X items)
- Memory: X people, X terms, X projects
- Dashboard: open in browser

Use /productivity:update to keep things current (add --comprehensive for a deep scan).
```
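
The task, people and project counts in this report could be derived from the files on disk. This sketch uses a hypothetical `count_items` helper and assumes that tasks are Markdown checkbox lines.

```python
import re
from pathlib import Path


def count_items(root: Path) -> dict[str, int]:
    """Hypothetical helper: gather counts shown in the final report."""
    memory = root / "memory"

    # Assumption: each task is a checkbox line such as "- [ ] ..." or "- [x] ...".
    tasks_text = (root / "TASKS.md").read_text(encoding="utf-8")
    tasks = re.findall(r"^[ \t]*- \[[ xX]\] ", tasks_text, flags=re.MULTILINE)

    return {
        "tasks": len(tasks),
        "people": len(list((memory / "people").glob("*.md"))),
        "projects": len(list((memory / "projects").glob("*.md"))),
    }
```

If the task template uses a different format, the parsing rule would need to change to match.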

## Notes

- If memory is already initialized, this command skips the bootstrap and just points the user to the dashboard
- Nicknames are critical — always capture how people are actually referred to
- If a source isn't available, skip it and note the gap
- Memory grows organically through natural conversation after bootstrap
