---
name: task-management
description: Simple task management using a shared TASKS.md file. Reference this when the user asks about their tasks, wants to add/complete tasks, or needs help tracking commitments.
user-invocable: false
---

# Task Management

Tasks are tracked in a simple `TASKS.md` file that both you and the user can edit.

## File Location

**Always use `TASKS.md` in the current working directory.**

- If it exists, read from and write to it
- If it doesn't exist, create it from the template below
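
A minimal sketch of this create-if-missing rule, assuming UTF-8 text. The `load_tasks` helper is hypothetical; the template string mirrors the one under Format & Template.

```python
from pathlib import Path

# Same headings as the template under "Format & Template".
TEMPLATE = "# Tasks\n\n## Active\n\n## Waiting On\n\n## Someday\n\n## Done\n"


def load_tasks(directory: Path) -> str:
    """Hypothetical helper: return TASKS.md, creating it only if it is missing."""
    path = directory / "TASKS.md"
    if not path.exists():
        # Never overwrite an existing file; the user may have edited it.
        path.write_text(TEMPLATE, encoding="utf-8")  # Assumption: UTF-8
    return path.read_text(encoding="utf-8")
```

Call it as `load_tasks(Path.cwd())` so the file lands in the current working directory.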

## Dashboard Setup (First Run)

A visual dashboard is available for managing tasks and memory. **On first interaction with tasks:**

1. Check if `dashboard.html` exists in the current working directory
2. If not, copy it from `${CLAUDE_PLUGIN_ROOT}/skills/dashboard.html` to the current working directory
3. Inform the user: "I've added the dashboard. Run `/productivity:start` to set up the full system."
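
Steps 1 and 2 can be sketched as a copy-once check. The `ensure_dashboard` helper is hypothetical, and `plugin_root` is assumed to be whatever path `${CLAUDE_PLUGIN_ROOT}` resolves to.

```python
import shutil
from pathlib import Path


def ensure_dashboard(workdir: Path, plugin_root: Path) -> bool:
    """Hypothetical helper: copy dashboard.html once; return True if it was added."""
    target = workdir / "dashboard.html"
    if target.exists():
        return False  # Already set up, so leave the existing copy alone.
    # Assumption: plugin_root is the resolved value of ${CLAUDE_PLUGIN_ROOT}.
    shutil.copyfile(plugin_root / "skills" / "dashboard.html", target)
    return True
```

The return value tells you whether the message in step 3 applies: show it only when the file was actually copied.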

The dashboard's task board:
- Reads from and writes to the same `TASKS.md` file
- Auto-saves changes
- Watches for external changes (stays in sync when you edit the file from the CLI)
- Supports drag-and-drop reordering of tasks and sections

## Format & Template

When creating a new `TASKS.md`, use this exact template (without example tasks):

```markdown
# Tasks

## Active

## Waiting On

## Someday

## Done
```

Task format:
- Open: `- [ ] **Task title** - context, for whom, due date`
- Details: sub-bullets under the task
- Completed: `- [x] ~~Task~~ (date)`
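
A minimal sketch of how these two line shapes can be built. The helper names and sample task are hypothetical, and ISO dates (`YYYY-MM-DD`) are an assumption, since the format doesn't fix a date style.

```python
from datetime import date
from typing import Optional


def open_line(title: str, context: str = "", person: str = "",
              due: Optional[date] = None) -> str:
    """Hypothetical helper: build an unchecked task line."""
    parts = []
    if context:
        parts.append(context)
    if person:
        parts.append(f"for {person}")
    if due:
        parts.append(f"due {due.isoformat()}")  # Assumption: ISO dates
    line = f"- [ ] **{title}**"
    # Only add the " - " separator when there is context to show.
    return line + " - " + ", ".join(parts) if parts else line


def done_line(title: str, completed: date) -> str:
    """Hypothetical helper: build a checked, struck-through task line."""
    return f"- [x] ~~{title}~~ ({completed.isoformat()})"


# Hypothetical sample task.
print(open_line("Send budget draft", "Q3 numbers", "Sam", date(2025, 3, 14)))
# - [ ] **Send budget draft** - Q3 numbers, for Sam, due 2025-03-14
print(done_line("Send budget draft", date(2025, 3, 13)))
# - [x] ~~Send budget draft~~ (2025-03-13)
```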

## How to Interact

**When the user asks "what's on my plate" / "my tasks":**
- Read `TASKS.md`
- Summarize the Active and Waiting On sections
- Highlight anything overdue or urgent
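
One way to sketch the summary, assuming due dates are written as `due YYYY-MM-DD`. The `summarize` helper is hypothetical and only flags overdue items; judging urgency is still up to you.

```python
import re
from datetime import date

# Assumption: due dates are written as "due YYYY-MM-DD".
DUE = re.compile(r"\bdue (\d{4}-\d{2}-\d{2})")


def summarize(text: str, today: date) -> dict:
    """Hypothetical helper: group open tasks and collect the overdue ones."""
    result = {"Active": [], "Waiting On": [], "Overdue": []}
    section = None
    for line in text.splitlines():
        if line.startswith("## "):
            section = line[3:].strip()
        elif section in ("Active", "Waiting On") and line.startswith("- [ ] "):
            result[section].append(line)
            match = DUE.search(line)
            # A task due today is not counted as overdue yet.
            if match and date.fromisoformat(match.group(1)) < today:
                result["Overdue"].append(line)
    return result
```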

**When the user says "add a task" / "remind me to":**
- Add it to the Active section in the `- [ ] **Task**` format
- Include context if provided (who it's for, due date)
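
A minimal sketch of the insert, assuming the `## Active` heading appears exactly as in the template and that new tasks go at the end of the section. The `add_task` helper is hypothetical.

```python
def add_task(text: str, task_line: str) -> str:
    """Hypothetical helper: append task_line to the end of the Active section."""
    lines = text.splitlines()
    start = lines.index("## Active")  # Assumption: heading matches the template
    # The section ends at the next "## " heading, or at the end of the file.
    end = next(
        (i for i in range(start + 1, len(lines)) if lines[i].startswith("## ")),
        len(lines),
    )
    # Step back over trailing blank lines so the task joins the existing list.
    while end > start + 1 and not lines[end - 1].strip():
        end -= 1
    if end == start + 1:
        lines[end:end] = ["", task_line]  # Empty section: blank line after heading
    else:
        lines.insert(end, task_line)
    return "\n".join(lines) + "\n"
```

Finding the section by heading rather than by position keeps this working after sections are reordered on the dashboard.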

**When the user says "done with X" / "finished X":**
- Find the matching task
- Change `[ ]` to `[x]`
- Strike through the title: `~~task~~`
- Add the completion date
- Move it to the Done section
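
These steps can be sketched as a single rewrite. The `complete_task` helper is hypothetical; it assumes an exact title match, ISO dates, indented sub-bullets, and newest-first order in Done.

```python
from datetime import date


def complete_task(text: str, title: str, today: date) -> str:
    """Hypothetical helper: check off a task and move it to the top of Done."""
    lines = text.splitlines()
    prefix = f"- [ ] **{title}**"  # Assumption: exact title match
    start = next((i for i, line in enumerate(lines) if line.startswith(prefix)), None)
    if start is None:
        raise ValueError(f"No open task titled {title!r}")

    # Indented sub-bullets belong to the task and move with it.
    end = start + 1
    while end < len(lines) and lines[end].startswith(("  ", "\t")):
        end += 1
    details = lines[start + 1:end]
    del lines[start:end]

    # Drop blank lines under the heading, then insert the entry with one blank line.
    at = lines.index("## Done") + 1
    while at < len(lines) and not lines[at].strip():
        del lines[at]
    entry = ["", f"- [x] ~~{title}~~ ({today.isoformat()})", *details]
    if at < len(lines) and lines[at].startswith("#"):
        entry.append("")  # Keep a gap if another section follows Done.
    lines[at:at] = entry
    return "\n".join(lines) + "\n"
```

The inline context after the title is dropped here because the completed format shows only the title and date.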

**When the user asks "what am I waiting on":**
- Read the Waiting On section
- Note how long each item has been waiting, based on its "since [date]"
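
A minimal sketch of the wait-time calculation, assuming items carry `since YYYY-MM-DD`. The `waiting_ages` helper is hypothetical.

```python
import re
from datetime import date

# Assumption: waiting items are tagged "since YYYY-MM-DD".
SINCE = re.compile(r"\bsince (\d{4}-\d{2}-\d{2})")


def waiting_ages(text: str, today: date) -> list:
    """Hypothetical helper: return (task line, days waiting) pairs."""
    ages = []
    in_waiting = False
    for line in text.splitlines():
        if line.startswith("## "):
            in_waiting = line[3:].strip() == "Waiting On"
        elif in_waiting and line.startswith("- [ ] "):
            match = SINCE.search(line)
            # None means the item has no "since" date to measure from.
            days = (today - date.fromisoformat(match.group(1))).days if match else None
            ages.append((line, days))
    return ages
```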

## Conventions

- **Bold** the task title for scannability
- Include "for [person]" when it's a commitment to someone
- Include "due [date]" for deadlines
- Include "since [date]" for waiting items
- Sub-bullets for additional context
- Keep Done section for ~1 week, then clear old items
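
The Done cleanup can be sketched as a filter. The `prune_done` helper is hypothetical; it reads "about a week" as 7 days and assumes ISO completion dates.

```python
import re
from datetime import date

# Assumption: completed lines end with "(YYYY-MM-DD)".
DONE = re.compile(r"^- \[x\] .*\((\d{4}-\d{2}-\d{2})\)\s*$")


def prune_done(text: str, today: date, keep_days: int = 7) -> str:
    """Hypothetical helper: drop Done items older than keep_days (assumed 7)."""
    kept = []
    in_done = False
    dropping = False
    for line in text.splitlines():
        if line.startswith("## "):
            in_done = line[3:].strip() == "Done"
            dropping = False
        elif in_done and not line.startswith(("  ", "\t")):
            match = DONE.match(line)
            # Lines without a parsable date are kept rather than guessed at.
            dropping = bool(match) and (
                today - date.fromisoformat(match.group(1))
            ).days > keep_days
        # Indented sub-bullets follow the keep/drop decision of their parent.
        if not dropping:
            kept.append(line)
    return "\n".join(kept) + "\n"
```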

## Extracting Tasks

When summarizing meetings or conversations, offer to add any tasks you extract:
- Commitments the user made ("I'll send that over")
- Action items assigned to the user
- Follow-ups that were mentioned

Always get the user's confirmation before adding extracted tasks.
