---
name: update
description: Sync tasks and refresh memory from your current activity. Use when pulling new assignments from your project tracker into TASKS.md, triaging stale or overdue tasks, filling memory gaps for unknown people or projects, or running a comprehensive scan to catch todos buried in chat and email.
argument-hint: "[--comprehensive]"
---

# Update Command

> If you see unfamiliar placeholders or need to check which tools are connected, see [CONNECTORS.md](../../CONNECTORS.md).

Keep your task list and memory current. Two modes:

- **Default:** Sync tasks from external tools, triage stale items, and check memory for gaps
- **`--comprehensive`:** Everything in Default, plus a deep scan of chat, email, calendar, and docs to flag missed todos and suggest new memories

## Usage

```bash
/productivity:update
/productivity:update --comprehensive
```

## Default Mode

### 1. Load Current State

Read `TASKS.md` and the `memory/` directory. If either is missing, suggest running `/productivity:start` first.
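
A minimal sketch of this precondition check, assuming `TASKS.md` and `memory/` sit side by side in one root directory. The helper name `missing_state` is hypothetical.

```python
from pathlib import Path


def missing_state(root: Path) -> list[str]:
    """Hypothetical helper: list the required items absent under root."""
    # Assumption: TASKS.md and memory/ share the same root directory.
    missing = []
    if not (root / "TASKS.md").is_file():
        missing.append("TASKS.md")
    if not (root / "memory").is_dir():
        missing.append("memory/")
    return missing
```

A non-empty result is the cue to suggest `/productivity:start`.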

### 2. Sync Tasks from External Sources

Check for available task sources:
- **Project tracker** (e.g. Asana, Linear, Jira), if its MCP server is connected
- **GitHub Issues**, if in a repo: `gh issue list --assignee=@me`

If no sources are available, skip to Step 3.
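
One way to pull GitHub Issues in machine-readable form, as a sketch. It adds `--state all` (`gh issue list` shows only open issues by default, and closed ones are needed to spot completed work) and `--json`. The function names and the normalized `title`/`url`/`done` shape are hypothetical.

```python
import json
import subprocess
from typing import Optional


def parse_issues(raw: str) -> list[dict]:
    """Hypothetical normalizer: gh JSON output -> title/url/done records."""
    return [
        {
            "title": issue["title"],
            "url": issue["url"],  # keep the external link
            "done": issue["state"].upper() == "CLOSED",
        }
        for issue in json.loads(raw)
    ]


def fetch_github_tasks() -> Optional[list[dict]]:
    """Hypothetical fetcher: return None when the source is unavailable."""
    cmd = [
        "gh", "issue", "list", "--assignee=@me",
        "--state", "all", "--json", "title,url,state",
    ]
    try:
        result = subprocess.run(cmd, capture_output=True, text=True, check=True)
    except (FileNotFoundError, subprocess.CalledProcessError):
        # gh is not installed, or it failed (e.g. not in a repo, not logged in).
        return None
    return parse_issues(result.stdout)
```

Returning `None` rather than an empty list keeps "source unavailable" distinct from "no issues assigned", so an outage does not make every local task look stale.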

**Fetch tasks assigned to the user** (open/in-progress). Compare against TASKS.md:

| External task | TASKS.md match? | Action |
|---------------|-----------------|--------|
| Found, not in TASKS.md | No match | Offer to add |
| Found, already in TASKS.md | Match by title (fuzzy) | Skip |
| In TASKS.md, not in external | No match | Flag as potentially stale |
| Completed externally | In Active section | Offer to mark done |

Present the diff and let the user decide what to add or complete.
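
The four table rows can be sketched as a single comparison. The skill does not specify a matching method, so this example swaps in `difflib.SequenceMatcher` with an assumed 0.8 threshold; `similar` and `diff_tasks` are hypothetical names.

```python
from difflib import SequenceMatcher

THRESHOLD = 0.8  # Assumption: tune against real task titles.


def similar(a: str, b: str) -> bool:
    """Hypothetical fuzzy match: case-insensitive similarity ratio."""
    ratio = SequenceMatcher(None, a.strip().lower(), b.strip().lower()).ratio()
    return ratio >= THRESHOLD


def diff_tasks(external: list[tuple[str, bool]], active: list[str]) -> dict:
    """Hypothetical diff of (title, done) pairs against Active titles."""
    result = {"add": [], "skip": [], "stale": [], "mark_done": []}
    matched = set()
    for title, done in external:
        # Take the first Active task whose title is close enough.
        match = next((t for t in active if similar(title, t)), None)
        if match is not None:
            matched.add(match)
            result["mark_done" if done else "skip"].append(match)
        elif not done:
            # Open externally but untracked locally.
            result["add"].append(title)
    # Local tasks that no external task matched.
    result["stale"] = [t for t in active if t not in matched]
    return result
```

The result is only a proposal: nothing is written to TASKS.md until the user confirms.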

### 3. Triage Stale Items

Review Active tasks in TASKS.md and flag:
- Tasks with due dates in the past
- Tasks in Active for 30+ days
- Tasks with no context (no person, no project)

Present each flagged task for triage: mark done, reschedule, or move to Someday?
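
The three staleness rules can be sketched as follows, assuming each task has already been parsed out of TASKS.md. The `Task` fields (including an `added` date for when the task entered Active) and `stale_reasons` are hypothetical.

```python
from dataclasses import dataclass
from datetime import date
from typing import Optional


@dataclass
class Task:
    # Assumption: hypothetical fields parsed from TASKS.md.
    title: str
    added: date  # when the task entered Active
    due: Optional[date] = None
    person: Optional[str] = None
    project: Optional[str] = None


def stale_reasons(task: Task, today: date) -> list[str]:
    """Hypothetical check: return every rule the task trips."""
    reasons = []
    if task.due is not None and task.due < today:
        reasons.append("overdue")
    if (today - task.added).days >= 30:
        reasons.append("active 30+ days")
    if not task.person and not task.project:
        reasons.append("no context")
    return reasons
```

Returning all reasons instead of a boolean lets the triage prompt say why each task was flagged.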

### 4. Decode Tasks for Memory Gaps

For each task, attempt to decode all entities (people, projects, acronyms, tools, links):

```
Task: "Send PSR to Todd re: Phoenix blockers"

Decode:
- PSR → ✓ Pipeline Status Report (in glossary)
- Todd → ✓ Todd Martinez (in people/)
- Phoenix → ? Not in memory
```

Track which entities are fully decoded and which are still gaps.
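
A rough sketch of the lookup, assuming memory has been flattened into a term-to-meaning dictionary. It uses a simple capitalization heuristic to pick candidate entities, which is an illustration rather than the skill's method; `decode` is a hypothetical name.

```python
import re
from typing import Optional


def decode(task: str, memory: dict[str, str]) -> dict[str, Optional[str]]:
    """Hypothetical decoder: map each candidate term to a meaning or None."""
    words = re.findall(r"[A-Za-z]+", task)
    # Assumption: capitalized words are entities; the first word is skipped
    # because it is usually the verb.
    terms = [w for w in words[1:] if w[0].isupper()]
    return {term: memory.get(term) for term in terms}


memory = {"PSR": "Pipeline Status Report", "Todd": "Todd Martinez"}
decoded = decode("Send PSR to Todd re: Phoenix blockers", memory)
gaps = [term for term, meaning in decoded.items() if meaning is None]
print(gaps)  # ['Phoenix']
```

The heuristic misses lowercase names and links, so it is best treated as a first pass.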

### 5. Fill Gaps

Present all unknown terms together in one prompt:
```
I found terms in your tasks I don't have context for:

1. "Phoenix" (from: "Send PSR to Todd re: Phoenix blockers")
   → What's Phoenix?

2. "Maya" (from: "sync with Maya on API design")
   → Who is Maya?
```

Add answers to the appropriate memory files (`people/`, `projects/`, `glossary.md`).
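
A sketch of grouping gaps so each term is asked about once, then routing the answer to a file. Those locations live under `memory/` with one `{name}.md` file per person or project; both helper names are hypothetical.

```python
from pathlib import PurePosixPath


def group_gaps(gaps: list[tuple[str, str]]) -> dict[str, list[str]]:
    """Hypothetical helper: group (term, task) pairs by term."""
    grouped: dict[str, list[str]] = {}
    for term, task in gaps:
        grouped.setdefault(term, []).append(task)
    return grouped


def memory_path(term: str, kind: str) -> PurePosixPath:
    """Hypothetical router: pick the file that should hold the answer."""
    # One {name}.md file per person or project under memory/.
    root = PurePosixPath("memory")
    slug = term.lower().replace(" ", "-")
    if kind == "person":
        return root / "people" / f"{slug}.md"
    if kind == "project":
        return root / "projects" / f"{slug}.md"
    # Acronyms and other terms share one glossary file.
    return root / "glossary.md"
```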

### 6. Capture Enrichment

Tasks often contain context that memory lacks. Extract it and, once the user confirms, update memory:
- **Links** from tasks → add to project/people files
- **Status changes** ("launch done") → update the project's status and demote it from CLAUDE.md
- **Relationships** ("Todd's sign-off on Maya's proposal") → cross-reference people
- **Deadlines** → add to project files
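
Links, status changes, and deadlines lend themselves to pattern matching, as in this sketch. The status keyword list, the ISO date format, and the name `extract_enrichment` are assumptions; relationships are left out because they need more than a regex.

```python
import re

URL = re.compile(r"https?://\S+")
# Assumption: an illustrative set of status keywords.
STATUS = re.compile(r"\b(\w+) (done|shipped|blocked)\b", re.IGNORECASE)
# Assumption: deadlines are written as YYYY-MM-DD.
DEADLINE = re.compile(r"\b\d{4}-\d{2}-\d{2}\b")


def extract_enrichment(task: str) -> dict:
    """Hypothetical extractor for links, status changes, and deadlines."""
    # Trim sentence punctuation that trails a URL.
    links = [url.rstrip(".,;)") for url in URL.findall(task)]
    # Drop URLs first so dates inside them are not read as deadlines.
    text = URL.sub(" ", task)
    return {
        "links": links,
        "status": STATUS.findall(text),
        "deadlines": DEADLINE.findall(text),
    }
```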

### 7. Report

```
Update complete:
- Tasks: +3 from project tracker, 1 completed, 2 triaged
- Memory: 2 gaps filled, 1 project enriched
- All tasks decoded ✓
```
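
A small sketch of building this report, assuming the counts were tallied during the earlier steps. The function names, parameters, and the "Still undecoded" line are hypothetical.

```python
def plural(n: int, noun: str) -> str:
    """Hypothetical helper: naive English pluralization."""
    return f"{n} {noun}" if n == 1 else f"{n} {noun}s"


def format_report(added: int, source: str, completed: int, triaged: int,
                  gaps_filled: int, enriched: int, open_gaps: list[str]) -> str:
    """Hypothetical formatter for the end-of-run summary."""
    lines = [
        "Update complete:",
        f"- Tasks: +{added} from {source}, {completed} completed, {triaged} triaged",
        f"- Memory: {plural(gaps_filled, 'gap')} filled, "
        f"{plural(enriched, 'project')} enriched",
    ]
    if open_gaps:
        # Assumption: list leftovers instead of claiming full coverage.
        lines.append(f"- Still undecoded: {', '.join(open_gaps)}")
    else:
        lines.append("- All tasks decoded ✓")
    return "\n".join(lines)
```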

## Comprehensive Mode (`--comprehensive`)

Everything in Default Mode, plus a deep scan of recent activity.

### Extra Step: Scan Activity Sources

Gather data from available MCP sources:
- **Chat:** Search recent messages, read active channels
- **Email:** Search sent messages
- **Documents:** List recently touched docs
- **Calendar:** List recent + upcoming events
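
A sketch of scanning only the connected sources. Each MCP source is modeled as a plain callable, or `None` when it is not connected; this shape and the name `scan_activity` are assumptions, not an MCP API.

```python
from typing import Callable, Optional

# Assumption: a hypothetical fetcher returns recent items as plain text.
Fetcher = Callable[[], list[str]]


def scan_activity(
    sources: dict[str, Optional[Fetcher]],
) -> tuple[dict[str, list[str]], list[str]]:
    """Hypothetical scan: return (activity by source, skipped source names)."""
    activity: dict[str, list[str]] = {}
    skipped: list[str] = []
    for name, fetch in sources.items():
        if fetch is None:
            skipped.append(name)  # not connected
        else:
            activity[name] = fetch()
    return activity, skipped
```

Tracking skipped sources lets the user see which parts of their activity were not covered.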

### Extra Step: Flag Missed Todos

Compare activity against TASKS.md. Surface action items that aren't tracked:

```
## Possible Missing Tasks

From your activity, these look like todos you haven't captured:

1. From chat (Jan 18):
   "I'll send the updated mockups by Friday"
   → Add to TASKS.md?

2. From meeting "Phoenix Standup" (Jan 17):
   You have a recurring meeting but no Phoenix tasks active
   → Anything needed here?

3. From email (Jan 16):
   "I'll review the API spec this week"
   → Add to TASKS.md?
```

Let the user pick which ones to add.
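
Items 1 and 3 above are first-person commitments, which a sketch like this can surface. The "I'll" / "I will" pattern, the word-overlap test, its 0.6 cutoff, and the function names are all assumptions for illustration.

```python
import re

# Assumption: commitments start with "I'll" (straight or curly) or "I will".
COMMITMENT = re.compile(r"\bI(?:['\u2019]ll| will)\s+(.+)", re.IGNORECASE)


def words(text: str) -> set[str]:
    """Hypothetical helper: lowercase word set."""
    return set(re.findall(r"\w+", text.lower()))


def is_tracked(action: str, tasks: list[str]) -> bool:
    """True if most words of some task title appear in the commitment."""
    for title in tasks:
        title_words = words(title)
        # Assumption: 60% overlap counts as already tracked.
        if title_words and len(title_words & words(action)) / len(title_words) >= 0.6:
            return True
    return False


def missed_todos(messages: list[str], tasks: list[str]) -> list[str]:
    """Hypothetical scan: commitments with no matching task."""
    found = []
    for message in messages:
        match = COMMITMENT.search(message)
        if match and not is_tracked(match.group(1), tasks):
            found.append(match.group(1))
    return found
```

Item 2 (a recurring meeting with no active tasks) needs a different check, comparing calendar titles against project names.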

### Extra Step: Suggest New Memories

Surface new entities not in memory:

```
## New People (not in memory)
| Name | Frequency | Context |
|------|-----------|---------|
| Maya Rodriguez | 12 mentions | design, UI reviews |
| Alex K | 8 mentions | DMs about API |

## New Projects/Topics
| Name | Frequency | Context |
|------|-----------|---------|
| Starlight | 15 mentions | planning docs, product |

## Suggested Cleanup
- **Horizon project** — No mentions in 30 days. Mark completed?
```

Group suggestions by confidence. Offer to add high-confidence items directly; ask the user for more context on low-confidence items.
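
The skill does not define confidence, so this sketch uses mention frequency as a stand-in. The cutoff of 10 mentions and the name `group_by_confidence` are assumptions.

```python
from collections import Counter

HIGH_CONFIDENCE = 10  # Assumption: illustrative mention cutoff.


def group_by_confidence(mentions: Counter, known: set[str]) -> dict[str, list[str]]:
    """Hypothetical split of unknown entities into high and low confidence."""
    groups: dict[str, list[str]] = {"high": [], "low": []}
    # most_common() yields the most frequently mentioned entities first.
    for name, count in mentions.most_common():
        if name in known:
            continue  # already in memory
        groups["high" if count >= HIGH_CONFIDENCE else "low"].append(name)
    return groups


mentions = Counter({"Maya Rodriguez": 12, "Alex K": 8, "Starlight": 15})
groups = group_by_confidence(mentions, known=set())
print(groups)  # {'high': ['Starlight', 'Maya Rodriguez'], 'low': ['Alex K']}
```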

## Notes

- Never auto-add tasks or memories without user confirmation
- External source links are preserved when available
- Fuzzy matching on task titles handles minor wording differences
- Safe to run frequently: it only makes updates when there is new information
- `--comprehensive` always runs interactively
